# Warmup: The Bridge

**Same task. Same companies. New interface.**

This is the company-briefing agent from the guided demo, assembled the breakout way. Instead of flipping three booleans, you pick tool categories, pick subagents, and edit the system prompt directly.

The point: make the jump from "guided tour" to "Lego assembly" in a domain you already know, before switching to a new one (support, SRE, etc.).

---

## How to run

```bash
./workshop breakout 00-warmup
```

---

## What to try

1. **Run the starting config.** It should feel like Stage 3 of the guided demo (tools + subagents + memory all on).
2. **Remove `"memory"` from `TOOL_CATEGORIES`** and re-run. Recognize the Stage 2 behavior?
3. **Empty out `SUBAGENTS`** (leave `"memory"` removed) and re-run. Recognize Stage 1?
4. **Rewrite `SYSTEM_PROMPT`.** In the guided demo this was locked in `agent.py`. Now it's yours.
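
Steps 1 to 3 peel off one capability at a time. Here is a minimal sketch of how each edit might line up with a guided-demo stage, assuming the stages are cumulative (Stage 1 = tools, Stage 2 = tools + subagents, Stage 3 = all three). Only `TOOL_CATEGORIES`, `SUBAGENTS`, and `"memory"` come from this breakout; `"research"`, `"analyst"`, and `matching_stage` are hypothetical, so your starting config will likely list different values.

```python
# Hypothetical values: "research" and "analyst" are placeholders.
TOOL_CATEGORIES = ["research", "memory"]
SUBAGENTS = ["analyst"]


def matching_stage(tool_categories, subagents):
    """Hypothetical helper: return the guided-demo stage a config resembles, or None."""
    has_tools = any(category != "memory" for category in tool_categories)
    has_subagents = bool(subagents)
    has_memory = "memory" in tool_categories
    # Assumption: each stage adds one capability on top of the previous one.
    stages = {
        (True, False, False): 1,
        (True, True, False): 2,
        (True, True, True): 3,
    }
    return stages.get((has_tools, has_subagents, has_memory))


# Step 1: the starting config.
print(matching_stage(TOOL_CATEGORIES, SUBAGENTS))  # 3

# Step 2: drop "memory".
without_memory = [c for c in TOOL_CATEGORIES if c != "memory"]
print(matching_stage(without_memory, SUBAGENTS))  # 2

# Step 3: also empty out the subagents.
print(matching_stage(without_memory, []))  # 1
```

Under that assumption, a config with memory but no subagents matches no stage, so the helper returns `None`.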

---

## The pattern connection

Open these two files side by side:

| Guided demo | Breakouts |
|---|---|
| `01-guided-demo/agent.py:build_options()` | `02-breakouts/_shared/agent_base.py:_build_options()` |

**They're the same pattern.** The guided demo's version checks three booleans and sets SDK options directly. The breakouts' version reads your lists and translates them into SDK options. Both end up building the same `ClaudeAgentOptions` shape.
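
A minimal sketch of that idea, not the code in either file: two builders with different inputs and one output shape. Every name below is hypothetical. `Options` is a stand-in for `ClaudeAgentOptions` (its fields are not the SDK's), and the catalog, tool names, and function signatures are made up for illustration.

```python
from dataclasses import dataclass

# Hypothetical lookup table: category name -> tool names.
TOOL_CATALOG = {
    "research": ["search_company"],
    "memory": ["save_note", "load_notes"],
}
LOCKED_PROMPT = "You write short company briefings."  # placeholder text


@dataclass
class Options:
    """Hypothetical stand-in for ClaudeAgentOptions; these are not the SDK's fields."""
    system_prompt: str
    tools: list
    subagents: list


def options_from_booleans(use_tools, use_subagents, use_memory):
    """Guided-demo style: each flag switches on a fixed bundle; the prompt is locked."""
    tools = []
    if use_tools:
        tools += TOOL_CATALOG["research"]
    if use_memory:
        tools += TOOL_CATALOG["memory"]
    subagents = ["analyst"] if use_subagents else []
    return Options(LOCKED_PROMPT, tools, subagents)


def options_from_lists(tool_categories, subagents, system_prompt):
    """Breakout style: expand each chosen category into its tools; the prompt is yours."""
    tools = [tool for category in tool_categories for tool in TOOL_CATALOG[category]]
    return Options(system_prompt, tools, list(subagents))


guided = options_from_booleans(True, True, True)
breakout = options_from_lists(["research", "memory"], ["analyst"], LOCKED_PROMPT)
print(guided == breakout)  # True
```

In this sketch, adding a capability to the boolean version means a new flag and a new branch, while the list version needs only a new catalog entry.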

Once you see that, you're ready for the real breakouts. Pick one:
[`chief-of-staff`](../chief-of-staff/) · [`customer-support`](../customer-support/) · [`sre-agent`](../sre-agent/) · [`account-intelligence`](../account-intelligence/) · [`freeform`](../freeform/)
